# Claude Customer Support Agent

A customizable customer support chat interface powered by Claude, using Amazon Bedrock Knowledge Bases for knowledge retrieval.

![preview](tutorial/preview.png)

## Key Features

- AI-powered chat using Anthropic's Claude model
- Amazon Bedrock integration for contextual knowledge retrieval
- Real-time thinking and debug information display
- Knowledge base source visualization
- User mood detection and appropriate agent redirection
- Highly customizable UI with shadcn/ui components

## Getting Started

1. Clone this repository
2. Install dependencies: `npm install` (requires Node.js 20 or later; the app uses the Anthropic TypeScript SDK, `@anthropic-ai/sdk` v1.x)
3. Set up your environment variables (see Configuration section)
4. Run the development server: `npm run dev`
5. Open [http://localhost:3000](http://localhost:3000) in your browser

## ⚙️ Configuration

Create a `.env.local` file in the root directory with the following variables:

```
ANTHROPIC_API_KEY=your_anthropic_api_key
BAWS_ACCESS_KEY_ID=your_aws_access_key
BAWS_SECRET_ACCESS_KEY=your_aws_secret_key
```

Note: The AWS variables are prefixed with a 'B' because AWS Amplify does not allow environment variable names that start with "AWS" (see the "Deploy with AWS Amplify" section).
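
Because of the prefix, the AWS SDK will not discover these credentials on its own (it looks for `AWS_ACCESS_KEY_ID` and `AWS_SECRET_ACCESS_KEY`), so they have to be read and passed in explicitly. A minimal sketch of one way to do that, where `loadSecrets` and `AppSecrets` are hypothetical names rather than code from this repository:

```typescript
type Env = Record<string, string | undefined>;

// Hypothetical shape for the three values in .env.local.
type AppSecrets = {
  anthropicApiKey: string;
  awsCredentials: { accessKeyId: string; secretAccessKey: string };
};

// Hypothetical helper: throws on the first variable that is unset or empty.
function loadSecrets(env: Env): AppSecrets {
  const read = (key: string): string => {
    const value = env[key];
    if (!value) {
      throw new Error(`Missing environment variable: ${key}`);
    }
    return value;
  };

  return {
    anthropicApiKey: read("ANTHROPIC_API_KEY"),
    // Map the B-prefixed names onto the field names AWS SDK v3 clients accept.
    awsCredentials: {
      accessKeyId: read("BAWS_ACCESS_KEY_ID"),
      secretAccessKey: read("BAWS_SECRET_ACCESS_KEY"),
    },
  };
}
```

Calling `loadSecrets(process.env)` from server-side code would surface a missing key as a clear error instead of a failed API call later on.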

## How to Get Your Keys

### Claude API Key

1. Visit [console.anthropic.com](https://console.anthropic.com/dashboard)
2. Sign up or log in to your account
3. Click on "Get API keys"
4. Copy the key and paste it into your `.env.local` file

### AWS Access Key and Secret Key

Follow these steps to obtain your AWS credentials:

1. Log in to the AWS Management Console
2. Navigate to the IAM (Identity and Access Management) dashboard
3. In the left sidebar, click on "Users"
4. Click "Create user" and follow the prompts to create a new user
   ![Add User](tutorial/create-user.png)
5. On the "Set permissions" page, select the "Attach policies directly" option
   ![Attach Policy](tutorial/attach.png)
6. On the same page, select the "AmazonBedrockFullAccess" policy
   ![Attach Policy](tutorial/bedrock.png)
7. Review and create the user
8. On the user's Summary page, click "Create access key"
9. Select "Application running on an AWS compute service", add a description if desired, then click "Create"
10. The Access Key ID and Secret Access Key are now displayed. These keys are only visible once, during creation, so save them securely
    ![Access Keys](tutorial/access-keys.png)
11. Copy these keys and paste them into your `.env.local` file

Note: Make sure to keep your keys secure and never share them publicly.
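
If you would rather script the console steps above, they correspond roughly to three IAM API actions. This sketch only lists the calls as data and does not send them; `planIamSetup` and the user name are hypothetical, and the policy ARN assumes the standard `aws` partition:

```typescript
type IamCall = { action: string; params: Record<string, string> };

// Assumes the standard "aws" partition (not GovCloud or China regions).
const BEDROCK_POLICY_ARN = "arn:aws:iam::aws:policy/AmazonBedrockFullAccess";

// Hypothetical helper: returns the IAM calls in the order they must run.
function planIamSetup(userName: string): IamCall[] {
  return [
    { action: "CreateUser", params: { UserName: userName } },
    {
      action: "AttachUserPolicy",
      params: { UserName: userName, PolicyArn: BEDROCK_POLICY_ARN },
    },
    // The secret access key is only returned in the response to this call.
    { action: "CreateAccessKey", params: { UserName: userName } },
  ];
}

// "support-agent" is a placeholder user name.
const iamPlan = planIamSetup("support-agent");
console.log(iamPlan.map((call) => call.action).join(" -> "));
```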


## Amazon Bedrock RAG Integration

This project uses Amazon Bedrock for Retrieval-Augmented Generation (RAG). To set it up:

1. Ensure you have an AWS account with Bedrock access.
2. Create a Bedrock knowledge base in your desired AWS region.
3. Index your documents and other sources in the knowledge base (see the "How to Create Your Own Knowledge Base" section).
4. In `ChatArea.tsx`, update the `knowledgeBases` array with your knowledge base IDs and names:

```typescript
const knowledgeBases: KnowledgeBase[] = [
  { id: "your-knowledge-base-id", name: "Your KB Name" },
  // Add more knowledge bases as needed
];
```

The application will use these knowledge bases for context retrieval during conversations.
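
To show where the knowledge base ID fits in, here is a minimal sketch of the two ends of a retrieval step: building the input for Bedrock's `Retrieve` action, and turning the returned passages into prompt context. The helper names, the flattened `RetrievedChunk` type, the result count, and the score threshold are all assumptions and may differ from what the app does:

```typescript
// Hypothetical, flattened view of one retrieval result.
type RetrievedChunk = { text: string; score: number };

// Builds the input for the Bedrock Retrieve action; 3 results is an assumed default.
function buildRetrieveInput(
  knowledgeBaseId: string,
  query: string,
  numberOfResults = 3,
) {
  return {
    knowledgeBaseId,
    retrievalQuery: { text: query },
    retrievalConfiguration: {
      vectorSearchConfiguration: { numberOfResults },
    },
  };
}

// Drops weak matches (0.5 is an assumed cutoff), orders the rest by score,
// and numbers them so the answer can refer back to its sources.
function buildContext(chunks: RetrievedChunk[], minScore = 0.5): string {
  return chunks
    .filter((chunk) => chunk.score >= minScore)
    .sort((a, b) => b.score - a.score)
    .map((chunk, i) => `[${i + 1}] ${chunk.text}`)
    .join("\n");
}
```

The resulting string could then be included in the prompt sent to Claude alongside the user's message.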

### How to Create Your Own Knowledge Base

To create your own knowledge base:

1. Go to your AWS Console and select Amazon Bedrock.
2. In the left side menu, click on "Knowledge base" under "More".
3. Click on "Create knowledge base".
   ![Create Knowledge Base](tutorial/create-knowledge-base.png)
4. Give your knowledge base a name. You can leave "Create a new service role" selected.
5. Choose a data source for your knowledge base. In this example, we'll use Amazon S3.
   ![Choose Source](tutorial/choose-source.png)

   Note: If you're using S3, first create a bucket to hold your files. You can upload the files either before or after creating the knowledge base.

6. Click "Next".
7. Choose the location of your source data. This can be S3 buckets, folders, or even single documents.
8. Click "Next".
9. Select your preferred embedding model. In this case, we'll use Titan Text Embeddings 2.
10. Select "Quick create a new vector store".
11. Confirm and create your knowledge base.
12. Once the knowledge base is created, copy its ID from the knowledge base overview.
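
The ID from the last step is the value that belongs in the `knowledgeBases` array. As a quick sanity check, the sketch below flags entries that still hold a placeholder or a name instead of an ID. It assumes IDs are 10 alphanumeric characters, and `findInvalidEntries` and the sample entries are hypothetical:

```typescript
type KnowledgeBase = { id: string; name: string };

// Assumption: knowledge base IDs are 10 alphanumeric characters.
const KB_ID_PATTERN = /^[0-9a-zA-Z]{10}$/;

// Hypothetical helper: returns the names of entries whose ID looks wrong.
function findInvalidEntries(knowledgeBases: KnowledgeBase[]): string[] {
  return knowledgeBases
    .filter((kb) => !KB_ID_PATTERN.test(kb.id))
    .map((kb) => kb.name);
}

const invalidEntries = findInvalidEntries([
  { id: "your-knowledge-base-id", name: "Your KB Name" }, // unreplaced placeholder
  { id: "ABCDE12345", name: "Product docs" }, // made-up ID in the assumed format
]);
console.log(invalidEntries);
```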


## Switching Models

This project supports multiple Claude models. Switching between them involves three pieces:

1. In `ChatArea.tsx`, the `models` array defines available models:

```typescript
const models: Model[] = [
  { id: "claude-haiku-4-5-20251001", name: "Claude Haiku 4.5" },
  { id: "claude-sonnet-4-6", name: "Claude Sonnet 4.6" },
  // Add more models as needed
];
```

2. The `selectedModel` state variable controls the currently selected model:

```typescript
const [selectedModel, setSelectedModel] = useState("claude-haiku-4-5-20251001");
```

3. A dropdown component in the UI updates `selectedModel` when the user picks a different model.
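
A minimal sketch of how the selected ID might reach the Messages API request, assuming you want unknown IDs to fall back to the first listed model. `resolveModelId`, `buildChatRequest`, and the `max_tokens` value are assumptions for illustration:

```typescript
type Model = { id: string; name: string };

const models: Model[] = [
  { id: "claude-haiku-4-5-20251001", name: "Claude Haiku 4.5" },
  { id: "claude-sonnet-4-6", name: "Claude Sonnet 4.6" },
];

// Hypothetical helper: accepts only IDs from the list, else uses the first entry.
function resolveModelId(requestedId: string): string {
  return models.some((model) => model.id === requestedId)
    ? requestedId
    : models[0].id;
}

// Hypothetical helper: builds a single-turn Messages API request body.
function buildChatRequest(selectedModel: string, userText: string) {
  return {
    model: resolveModelId(selectedModel),
    max_tokens: 1024, // assumed limit
    messages: [{ role: "user" as const, content: userText }],
  };
}
```

Checking the ID against the list keeps a stale or mistyped value from being sent to the API.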


## Customization

This project is built on shadcn/ui components, which you can customize in several places:

* Modify the UI components in the `components/ui` directory
* Adjust the theme in `app/globals.css`
* Customize the layout and functionality in individual component files
* Modify the theme colors and styles by editing the `styles/themes.js` file:

```javascript
// styles/themes.js
export const themes = {
  neutral: {
    light: {
      // Light mode colors for neutral theme
    },
    dark: {
      // Dark mode colors for neutral theme
    }
  },
  // Add more themes here
};
```
You can add new themes or modify existing ones by adjusting the color values in this file.

## Deploy with AWS Amplify

To deploy this application using AWS Amplify, follow these steps:

1. Go to your AWS Console and select Amplify.
2. Click on "Create new app".
3. Select GitHub (or your preferred provider) as the source.
4. Choose this repository.
5. Edit the build settings YAML file to contain:

   ```yaml
   version: 1
   frontend:
     phases:
       preBuild:
         commands:
           - npm ci --cache .npm --prefer-offline
       build:
         commands:
           - npm run build # Next.js build runs first
           - echo "ANTHROPIC_API_KEY=$ANTHROPIC_API_KEY" >> .env
           - echo "KNOWLEDGE_BASE_ID=$KNOWLEDGE_BASE_ID" >> .env
           - echo "BAWS_ACCESS_KEY_ID=$BAWS_ACCESS_KEY_ID" >> .env
           - echo "BAWS_SECRET_ACCESS_KEY=$BAWS_SECRET_ACCESS_KEY" >> .env
     artifacts:
       baseDirectory: .next
       files:
         - "**/*"
     cache:
       paths:
         - .next/cache/**/*
         - .npm/**/*
   ```

6. Choose to create a new service role or use an existing one. Refer to the "Service Role" section for more information.
7. Click on "Advanced settings" and add your environment variables:

   ```
   ANTHROPIC_API_KEY=your_anthropic_api_key
   BAWS_ACCESS_KEY_ID=your_aws_access_key
   BAWS_SECRET_ACCESS_KEY=your_aws_secret_key
   ```
   The AWS variables are prefixed with a 'B' because Amplify doesn't allow environment variable names that start with "AWS".

8. Click "Save and deploy" to start the deployment process.

Your application will now be deployed using AWS Amplify.
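
The YAML in step 5 and the variables in step 7 need to agree, since an unset variable is written to `.env` with an empty value. A small pre-deploy check could compare the two. `checkAmplifyEnv` is a hypothetical helper that assumes variables appear as `$UPPER_CASE` names and does not account for variables Amplify provides itself:

```typescript
// Hypothetical helper: compares the build YAML with the configured variable names.
function checkAmplifyEnv(buildSpec: string, configured: string[]) {
  // Assumption: references are written as $NAME, not ${NAME}.
  const matches: string[] = buildSpec.match(/\$[A-Z][A-Z0-9_]*/g) ?? [];
  const referenced = Array.from(new Set(matches.map((m) => m.slice(1))));

  return {
    // Used by the build commands but never configured.
    missing: referenced.filter((key) => !configured.includes(key)),
    // Configured with a prefix that Amplify does not allow.
    reserved: configured.filter((key) => key.startsWith("AWS")),
  };
}

const report = checkAmplifyEnv(
  [
    'echo "ANTHROPIC_API_KEY=$ANTHROPIC_API_KEY" >> .env',
    'echo "KNOWLEDGE_BASE_ID=$KNOWLEDGE_BASE_ID" >> .env',
  ].join("\n"),
  ["ANTHROPIC_API_KEY", "BAWS_ACCESS_KEY_ID", "BAWS_SECRET_ACCESS_KEY"],
);
console.log(report);
```

Here `KNOWLEDGE_BASE_ID` is reported as missing, because the YAML references it but step 7 does not list it.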


### Service Role

If you chose to create a new service role, complete these steps once your application is deployed:

1. Go to your deployments page
2. Select the deployment you just created
3. Click on "App settings"
4. Copy the Service role ARN
5. Go to the IAM console and find this role
6. Attach the "AmazonBedrockFullAccess" policy to the role

This ensures that your Amplify app has the necessary permissions to interact with Amazon Bedrock.
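
The console gives you an ARN, while IAM looks roles up by name, which is the last segment of the ARN. A minimal sketch that derives the parameters for the `AttachRolePolicy` action, assuming the standard `aws` partition; `attachPolicyParams` and the sample ARN are hypothetical:

```typescript
// Hypothetical helper: turns a service role ARN into AttachRolePolicy parameters.
function attachPolicyParams(roleArn: string) {
  // The optional middle group skips a role path such as "service-role/".
  const match = /^arn:aws:iam::\d{12}:role\/(?:.+\/)?([^/]+)$/.exec(roleArn);
  if (!match) {
    throw new Error(`Not an IAM role ARN: ${roleArn}`);
  }
  return {
    RoleName: match[1],
    PolicyArn: "arn:aws:iam::aws:policy/AmazonBedrockFullAccess",
  };
}

// Made-up account ID and role name.
const attachParams = attachPolicyParams(
  "arn:aws:iam::123456789012:role/service-role/ExampleAmplifyRole",
);
console.log(attachParams.RoleName); // prints "ExampleAmplifyRole"
```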

## Customized Deployment and Development

You can include or exclude the left and right sidebars in both development and deployment builds.

### Configuration

The `config.ts` file reads environment variables to decide which sidebars to include:

```typescript
typescriptCopytype Config = {
  includeLeftSidebar: boolean;
  includeRightSidebar: boolean;
};

const config: Config = {
  includeLeftSidebar: process.env.NEXT_PUBLIC_INCLUDE_LEFT_SIDEBAR === "true",
  includeRightSidebar: process.env.NEXT_PUBLIC_INCLUDE_RIGHT_SIDEBAR === "true",
};

export default config;
```

This configuration uses two environment variables:

- `NEXT_PUBLIC_INCLUDE_LEFT_SIDEBAR`: Set to "true" to include the left sidebar
- `NEXT_PUBLIC_INCLUDE_RIGHT_SIDEBAR`: Set to "true" to include the right sidebar
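
Because the comparison is a strict match against the string "true", any other value (including "TRUE", "1", or an unset variable) excludes the sidebar. The sketch below illustrates that behavior; `isEnabled`, `visiblePanels`, and the panel labels are hypothetical and not part of the repository:

```typescript
type Config = {
  includeLeftSidebar: boolean;
  includeRightSidebar: boolean;
};

// Same strict comparison that config.ts applies to each variable.
function isEnabled(value: string | undefined): boolean {
  return value === "true";
}

// Hypothetical helper: lists the panels to render, left to right.
function visiblePanels(config: Config): string[] {
  const panels: string[] = [];
  if (config.includeLeftSidebar) panels.push("left");
  panels.push("chat"); // the chat area is always present
  if (config.includeRightSidebar) panels.push("right");
  return panels;
}

const layout = visiblePanels({
  includeLeftSidebar: isEnabled("true"),
  includeRightSidebar: isEnabled("TRUE"), // wrong case, so excluded
});
console.log(layout.join(", ")); // prints "left, chat"
```

Next.js inlines `NEXT_PUBLIC_` variables at build time, so changing them for a production app requires a rebuild.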

## NPM Scripts

The `package.json` file includes a script for each configuration:

```bash
npm run dev: Runs the full app with both sidebars (default)
npm run build: Builds the full app with both sidebars (default)
npm run dev:full: Same as npm run dev
npm run dev:left: Runs the app with only the left sidebar
npm run dev:right: Runs the app with only the right sidebar
npm run dev:chat: Runs the app with just the chat area (no sidebars)
npm run build:full: Same as npm run build
npm run build:left: Builds the app with only the left sidebar
npm run build:right: Builds the app with only the right sidebar
npm run build:chat: Builds the app with just the chat area (no sidebars)
```

### Usage

To use a specific configuration:

- For development: run the desired script (e.g., `npm run dev:left`)
- For production: build with the desired script (e.g., `npm run build:right`)

Each script sets the sidebar environment variables before running or building the application, so you can switch layouts for testing, development, or deployment without editing code.
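
A sketch of how the four variants map onto the two variables. `sidebarEnv` is a hypothetical helper, so check `package.json` for the actual commands:

```typescript
type Variant = "full" | "left" | "right" | "chat";

// Hypothetical helper: returns the variable values for a variant like "left".
function sidebarEnv(variant: Variant): Record<string, string> {
  const left = variant === "full" || variant === "left";
  const right = variant === "full" || variant === "right";
  return {
    NEXT_PUBLIC_INCLUDE_LEFT_SIDEBAR: String(left),
    NEXT_PUBLIC_INCLUDE_RIGHT_SIDEBAR: String(right),
  };
}

console.log(sidebarEnv("left"));
```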

## Appendix

This project is a prototype and is provided on an "as-is" basis. It is not intended for production use and may contain bugs, errors, or inconsistencies. By using this prototype, you acknowledge and agree that:
- The software is provided in a pre-release, beta, or trial form.
- It may not be suitable for production or mission-critical environments.
- The developers are not responsible for any issues, data loss, or damages resulting from its use.
- No warranties or guarantees of any kind are provided, either expressed or implied.
- Support for this prototype may be limited or unavailable.
- Use of this prototype is at your own risk. We encourage you to report any issues or provide feedback to help improve future versions.
